`viewer.html.gz` is the single-file browser viewer served by
`ant beta:sessions connect --web`. It is a prebuilt build of the Console
session viewer, vendored here as an opaque artifact (its source is not part
of this repository), stored gzipped, and embedded into the binary as-is.
What it expects from this process (the injected config, the SSE frames, and
the send bodies) is the wire protocol implemented in `../server.go` (config,
send bodies) and `../hub.go` (SSE frames).
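
When comparing the stream against what the viewer expects, it can help to
look at the raw payloads. A minimal sketch, assuming standard SSE framing
with LF line endings; the `sse_data` helper, the `example` event name, and
the payload are hypothetical and are not the frames `../hub.go` defines:

```sh
# Hypothetical helper: print the value of every SSE "data:" line on stdin.
# Assumes LF line endings; other fields and ":" comment lines are skipped.
sse_data() {
    while IFS= read -r line; do
        case $line in
            data:*)
                line=${line#data:}
                # SSE drops at most one space after the colon.
                printf '%s\n' "${line# }"
                ;;
        esac
    done
}

# Hypothetical frame followed by a comment line.
printf 'event: example\ndata: {"n":1}\n\n: comment\n\n' | sse_data
# prints {"n":1}
```

The `read` loop prints each payload as soon as its line arrives, so it also
works on a live stream piped from `curl -sN`.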

To see which build is vendored, read the `session-viewer-build` meta tag
(run from this directory):

    gunzip -c viewer.html.gz | grep -o '<meta name="session-viewer-build"[^>]*>'
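
That command prints the whole tag. A minimal sketch for scripts that need
only the value, assuming the tag carries it in a double-quoted `content`
attribute; the `viewer_build` helper and the `example-123` value are
hypothetical:

```sh
# Hypothetical helper: print the build value from a gzipped viewer file.
# Assumption: the value is in a double-quoted content="..." attribute.
viewer_build() {
    gunzip -c "$1" |
        grep -o '<meta name="session-viewer-build"[^>]*>' |
        sed -n 's/.*content="\([^"]*\)".*/\1/p'
}

# Try it on a throwaway file holding a hypothetical build value.
work=$(mktemp -d)
printf '<head><meta name="session-viewer-build" content="example-123"></head>\n' |
    gzip -9 -n -c > "$work/viewer.html.gz"
viewer_build "$work/viewer.html.gz"
# prints example-123
rm -rf "$work"
```

If the tag is missing or has no `content` attribute, the helper prints
nothing.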

To update, gzip a newer build over the file. `-n` leaves the original file
name and timestamp out of the gzip header, which keeps the output
reproducible; `-9` selects maximum compression:

    gzip -9 -n -c path/to/viewer.html > viewer.html.gz
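
The shell truncates `viewer.html.gz` before `gzip` runs, so a mistyped source
path leaves an empty file behind. A minimal sketch of a more cautious update
that replaces the file only after a round-trip check; the `update_viewer`
helper, the `.tmp` suffix, and the demo file names are hypothetical:

```sh
# Hypothetical helper: compress $1 into $2, replacing $2 only on success.
update_viewer() {
    src=$1
    dst=$2
    tmp="$dst.tmp" # hypothetical scratch name next to the target
    # Compress, then check that decompressing gives back the source bytes.
    if gzip -9 -n -c "$src" > "$tmp" &&
        gunzip -c "$tmp" | cmp -s - "$src"; then
        mv "$tmp" "$dst"
    else
        rm -f "$tmp"
        return 1
    fi
}

# Compress the same content twice, changing its mtime in between.
work=$(mktemp -d)
printf '<html></html>\n' > "$work/viewer.html"
update_viewer "$work/viewer.html" "$work/first.gz"
touch -t 200001010000 "$work/viewer.html"
update_viewer "$work/viewer.html" "$work/second.gz"
cmp -s "$work/first.gz" "$work/second.gz" && echo reproducible
# prints reproducible
rm -rf "$work"
```

Byte-identical output assumes the same `gzip` implementation and version,
since different compressors may encode the same input differently.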
